# Backends: mapping your systems

`StorefrontBackend` and `MerchantBackend` translate your systems into the records the
agents read. This guide covers identity and credentials, ordered flows, checkout, products
with options, merchant writes, and missing figures. The method docstrings in each role's
`backend.py` and `types.py` are the contract. The retail and telecom examples show all of it
running.

## Step 1: Decide who the caller is and how you authenticate

**Bind identity at session start.** Your host authenticates the caller and starts a session
with the principal it resolved: a customer id for the shopping agent, a merchant id and an
operator for the merchant agent. Every backend method receives that session object and
reads the identity from it. No route and no tool argument ever carries a user id.

**Keep the credential beside the identity.** Whatever your backend needs to call your
platform for that principal lives with the session, never with the model:

- A per-customer token: put it on a subclass of the session context, or in a store your host
  fills at sign-in and the backend reads by customer id.
- A service credential: pass it to the backend's constructor.
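
A minimal sketch of both placements. `SessionContext`, `TokenSession`, `OrdersBackend`, the
request path, and the header names are hypothetical stand-ins, not this repo's classes or your
platform's API. The only value the model supplies is `limit`.

```python
from dataclasses import dataclass, field


@dataclass(frozen=True)
class SessionContext:
    """Hypothetical stand-in for the session object the host starts."""

    session_id: str
    customer_id: str


@dataclass(frozen=True)
class TokenSession(SessionContext):
    """Adds the per-customer token; repr=False keeps it out of the printed form."""

    platform_token: str = field(repr=False)


class OrdersBackend:
    """Hypothetical backend holding a service credential."""

    def __init__(self, service_key: str) -> None:
        self._service_key = service_key  # one credential for every session

    def order_request(self, session: TokenSession, limit: int) -> dict:
        # Identity and token come from the session; path and headers are assumptions.
        return {
            "path": f"/customers/{session.customer_id}/orders",
            "params": {"limit": limit},
            "headers": {
                "Authorization": f"Bearer {session.platform_token}",
                "X-Service-Key": self._service_key,
            },
        }
```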

**Treat a guest as a principal.** Mark the session as a guest. When a read needs an account
(order history, saved addresses), raise an exception that your executor subclass turns into "ask
the customer to sign in". When the guest signs in, start a new session. The example hosts
take a demo profile id at session start as a stand-in for real sign-in.
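
One way the guest path could look. `Session`, `is_guest`, `SignInRequired`, `run_tool`, and the
order data are hypothetical; `run_tool` plays the part of the executor subclass.

```python
from dataclasses import dataclass


@dataclass(frozen=True)
class Session:
    """Hypothetical session: a guest is still a principal, with a flag."""

    principal_id: str
    is_guest: bool


class SignInRequired(Exception):
    """Hypothetical exception: the read needs an account."""


ORDERS = {"c-1": ["o-100"]}  # illustrative data


def order_history(session: Session) -> list:
    if session.is_guest:
        raise SignInRequired("order history")
    return ORDERS.get(session.principal_id, [])


def run_tool(session: Session) -> dict:
    # Stand-in for the executor subclass: turns the exception into an instruction.
    try:
        return {"orders": order_history(session)}
    except SignInRequired as exc:
        return {"error": f"Ask the customer to sign in to see {exc}."}
```

The session is frozen here so that sign-in has to produce a new session instead of flipping
the flag on the old one.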

**On Managed Agents,** the platform holds one credential per MCP server in a vault, and your
MCP server derives the customer from the authenticated request. Carry a per-customer
identity as one vault credential per customer session, or as a signed claim your gateway
verifies on each request.
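
A minimal sketch of the signed-claim option, assuming an HMAC-SHA256 signature over a customer
id and an expiry time with a secret shared by the issuer and the gateway. The claim format and
both function names are hypothetical; a standard token format would serve the same purpose.

```python
import hashlib
import hmac


def _mac(secret: bytes, payload: str) -> str:
    return hmac.new(secret, payload.encode(), hashlib.sha256).hexdigest()


def sign_claim(secret: bytes, customer_id: str, expires_at: int) -> str:
    # Assumed format: "<customer id>.<expiry in epoch seconds>.<hex MAC>".
    payload = f"{customer_id}.{expires_at}"
    return f"{payload}.{_mac(secret, payload)}"


def verify_claim(secret: bytes, claim: str, now: int) -> str:
    """Return the customer id, or raise if the claim is forged or expired."""
    payload, _, mac = claim.rpartition(".")
    # compare_digest avoids leaking the match length through timing.
    if not hmac.compare_digest(mac.encode(), _mac(secret, payload).encode()):
        raise PermissionError("bad signature")
    customer_id, _, expires_at = payload.rpartition(".")
    if now >= int(expires_at):
        raise PermissionError("claim expired")
    return customer_id
```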

## Step 2: Keep multi-step flows in order

Some flows only make sense in sequence: verify identity, then check eligibility, then
submit; hold seats, then confirm. The backend enforces that order.

1. Keep the flow's state in the backend, keyed by session.
2. When a call arrives before the step it depends on, raise your own exception class.
3. Map that class in an executor subclass (`domain_error`) so the tool result names the
   missing step instead of reading as a system failure. The model then tells the customer
   what comes first.
4. For a write your platform deduplicates, derive an idempotency key from the session id
   and a hash of the cart lines.
5. When the customer completes a step outside the conversation (a payment page, a
   verification code), have the host queue an app event on the session; the next turn reads
   it.
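
Items 1 and 2 can be sketched as follows. The step names, `StepMissing`, and `FlowBackend`
are hypothetical.

```python
from collections import defaultdict

STEPS = ("verify_identity", "check_eligibility", "submit")  # hypothetical flow


class StepMissing(Exception):
    """Hypothetical exception naming the first step not yet completed."""

    def __init__(self, step: str) -> None:
        super().__init__(step)
        self.step = step


class FlowBackend:
    def __init__(self) -> None:
        self._done = defaultdict(set)  # session id -> completed steps

    def run(self, session_id: str, step: str) -> str:
        done = self._done[session_id]
        for earlier in STEPS[: STEPS.index(step)]:
            if earlier not in done:
                raise StepMissing(earlier)
        done.add(step)
        return f"{step} done"
```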

The entertainment example's ticketing engine enforces hold limits, expiry, and ownership
this way, and its executor subclass relays the engine's messages to the model.
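
For item 4, a minimal sketch of the key, assuming each cart line carries `product_id` and
`quantity`. The function name, the key format, and the choice of SHA-256 are assumptions.

```python
import hashlib
import json


def idempotency_key(session_id: str, lines: list) -> str:
    """Hypothetical helper: same session and same cart give the same key."""
    # Sorting makes the hash independent of the order lines were added in.
    pairs = sorted((line["product_id"], line["quantity"]) for line in lines)
    canonical = json.dumps(pairs, separators=(",", ":"))
    digest = hashlib.sha256(canonical.encode()).hexdigest()
    return f"{session_id}:{digest[:32]}"
```

A retry of the same write reuses the key, while any change to the cart produces a new one.
With this key alone, a deliberate second write of an identical cart in the same session would
also look like a retry.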

## Step 3: Decide how checkout completes

The `checkout` tool ends the agent's part: it renders the cart. Nothing in this repo places
an order or takes payment. Pick one of three handoffs for the checkout card:

| Your situation | What the card does | What you implement |
|---|---|---|
| Checkout is a route in your own app | Links to that route | Nothing; the default applies |
| Platform hosted checkout (the cart API cannot take payment server-side) | Opens the platform's hosted checkout URL | `checkout_handoff` returns the URL for this cart |
| Marketplace where each seller checks out separately | Shows one link per seller | `checkout_handoff` returns one entry per seller |

The executor adds what `checkout_handoff` returns to the card's payload after the model's
call, so the URL never passes through the model. The example cards link only `https` URLs.
When payment completes, queue an app event so the next turn knows.

## Step 4: Map products with options

A product or listing record is one of three shapes:

| Shape | How to recognize it | What the agents do with it |
|---|---|---|
| Plain | No options | Search returns it; the cart, price updates, and restocks take its id |
| Family | Has `options`, e.g. size: twin, queen, king | Search returns it; details list its variants. Cart, price, and restock writes need a variant id; pause, promotion, and content edits may name the family |
| Variant | Has `option_values` (one value per option) and `variant_of` (the family's id) | Returned inside its family's details with its own id, price, and stock; the cart, price updates, and restocks take its id |

A variant's id goes wherever a product or listing id goes; there is no separate variant-id
field. Family and variant ids share one namespace, so if a parent's platform id can equal a
child's, prefix the family id in your backend. Search matches option values as well as
attributes, so a filter like size = king works. A backend that has already resolved every
option from the query may return the variant from search; otherwise search returns
families.
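
A small sketch of the three shapes, the id prefix, and the filter match, with records as plain
dicts. The function names and the `fam-` prefix are hypothetical.

```python
def shape(record: dict) -> str:
    """Classify a record by the fields it carries."""
    if record.get("variant_of"):
        return "variant"
    return "family" if record.get("options") else "plain"


def family_id(platform_id: str) -> str:
    # Hypothetical prefix: keeps a parent's id distinct from a child's equal id.
    return f"fam-{platform_id}"


def matches(record: dict, name: str, value: str) -> bool:
    """True when an attribute or an option value satisfies the filter."""
    return (
        record.get("attributes", {}).get(name) == value
        or value in record.get("options", {}).get(name, [])
        or record.get("option_values", {}).get(name) == value
    )
```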

**Mapping from common catalog models.**

| Your catalog | Family | Variant | Plain |
|---|---|---|---|
| Parent and child records; the parent is not purchasable | The parent: its id, content, and variation attributes as options | Each child: id, price, stock, option values, parent id | A standalone product |
| Every row is a purchasable SKU; siblings share a group key (a shopping feed) | Synthesized: a prefixed group key as the id, the first row's title and image, options collected from the rows; details resolve that id | Each row, with the synthesized id as its family | A row with no group |
| A product shell that always has variants; price and stock only on variants | The product: id, content, option names and values | Each variant | A one-variant product, served under the variant's id with no options |

```text
your platform                              this record
product  P-88  "Trail Tee"                 {"product_id": "P-88", "title": "Trail Tee", "price": 24.0,
  option  size: S M L                       "options": {"size": ["S", "M", "L"]}}
  variant V-1  S  24.00  12 in stock       details.variants[0] = {"product_id": "V-1", "price": 24.0,
  variant V-2  M  24.00   0 in stock         "in_stock": true, "option_values": {"size": "S"},
  variant V-3  L  26.00   4 in stock         "variant_of": "P-88"}  … and V-2, V-3
```
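
The shopping-feed row of the table is the one that needs a synthesized family. A minimal
sketch, assuming feed rows with hypothetical keys (`sku`, `group`, `image`, `stock`) and a
`grp-` prefix:

```python
def group_feed(rows: list) -> tuple:
    """Hypothetical mapper: return (plain records, synthesized families)."""
    plain, families = [], {}
    for row in rows:
        record = {
            "product_id": row["sku"],
            "price": row["price"],
            "in_stock": row["stock"] > 0,
        }
        if not row.get("group"):
            plain.append({**record, "title": row["title"]})
            continue
        fid = f"grp-{row['group']}"  # prefixed so it stays apart from SKU ids
        # setdefault keeps the first row's title and image for the family.
        family = families.setdefault(fid, {
            "product_id": fid,
            "title": row["title"],
            "image": row.get("image"),
            "options": {},
            "variants": [],
        })
        for name, value in row["option_values"].items():
            values = family["options"].setdefault(name, [])
            if value not in values:  # first-seen order, no duplicates
                values.append(value)
        family["variants"].append(
            {**record, "option_values": row["option_values"], "variant_of": fid}
        )
    return plain, list(families.values())
```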

**What is not a variant.**

- A price or availability computed per request (a nightly rate for searched dates, a fare
  for a party size, a seat). The request's dimensions arrive as search filters and the
  record returned is a quote for that context. The travel example prices its stays this way. A
  booking engine whose room types are stocked and priced apart may still list them as
  variants of a property.
- Siblings that differ in more than their option values (ticket tiers with their own
  sections and fees; plan tiers with their own allowances). Keep them as separate records
  grouped by an attribute, as the entertainment example does.
- One product sold by several sellers at different prices. A record has one price: return
  the offer you would sell, or list each offer as its own record.
- Built-to-order products, bundles, and menu items with modifiers. The choices travel as
  request attributes or in your own cart extension, and the backend prices them.
- Goods priced by measured weight. Quantity counts whole units, so sell them as fixed packs,
  which may themselves be variants.
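
To illustrate the first case, a sketch of a per-request quote: the dates come in as filters,
and the record keeps one id whatever the dates. `quote_stay`, the base rate, and the weekend
surcharge are hypothetical and are not the travel example's pricing.

```python
from datetime import date, timedelta

BASE_RATE = {"stay-7": 120.0}  # hypothetical nightly rate


def quote_stay(product_id: str, check_in: date, check_out: date) -> dict:
    """Return a record priced for these dates only; no variant is created."""
    nights = [check_in + timedelta(days=i) for i in range((check_out - check_in).days)]
    if not nights:
        raise ValueError("check_out must be after check_in")
    base = BASE_RATE[product_id]
    # Assumed rule: Friday and Saturday nights (weekday 4 and 5) cost 25% more.
    total = sum(base * (1.25 if night.weekday() in (4, 5) else 1.0) for night in nights)
    return {"product_id": product_id, "price": total}
```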

**A family's own figures.**

- Storefront price is the lowest price among in-stock variants (a "from" price); a family is
  in stock while any variant is.
- Portal price is the lowest price among all variants, in stock or not, so the catalog does
  not show a price change when a size sells out; stock is the sum across variants. The portal
  reads the per-variant range from the pricing context.
- Title, description, and image describe the family. A variant may override any field it
  inherits (a color with its own image). Inside the family's details each variant is a
  compact row: id, option values, price, stock, and only the fields that differ.
- Only the variants listed exist. If the king/blush row is absent, the product is not sold in
  king/blush; the agent says so and offers the nearest listed variant.
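
The two price rules can be sketched on the Trail Tee figures. The function names and the
`stock` key are hypothetical, and the sketch leaves out the storefront price of a fully
sold-out family.

```python
def storefront_figures(variants: list) -> dict:
    in_stock = [v for v in variants if v["stock"] > 0]
    if not in_stock:
        return {"in_stock": False}  # price left out of this sketch
    return {"price": min(v["price"] for v in in_stock), "in_stock": True}


def portal_figures(variants: list) -> dict:
    # Stock does not affect the price, so a sell-out leaves it unchanged.
    return {
        "price": min(v["price"] for v in variants),
        "stock": sum(v["stock"] for v in variants),
    }


TRAIL_TEE = [
    {"product_id": "V-1", "price": 24.0, "stock": 12},
    {"product_id": "V-2", "price": 24.0, "stock": 0},
    {"product_id": "V-3", "price": 26.0, "stock": 4},
]
```

Both prices start at 24.00. If V-1 sells out, the storefront price rises to 26.00 and the
portal price stays at 24.00.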

**How many variants.** Details return every variant of a family inside one fenced result,
capped at `max_fenced_chars` (12,000 characters by default). A compact row is 70 to 120
characters, so a family holds up to about sixty variants. Serve a larger matrix as one
family per leading option: a shoe in eight colors and fourteen sizes becomes eight families
of fourteen. Past the cap the result is cut short with no error, so check your largest
family against it.
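
A sketch of the size check and the split. Both helpers and the derived family id are
hypothetical; give the size check the full text of the details result.

```python
from collections import defaultdict


def fits(result: str, max_fenced_chars: int = 12_000) -> bool:
    return len(result) <= max_fenced_chars


def split_by_option(family_id: str, variants: list, leading: str) -> dict:
    """Return {new family id: its variants}, one family per leading value."""
    families = defaultdict(list)
    for variant in variants:
        values = variant["option_values"]
        new_id = f"{family_id}-{values[leading]}"  # hypothetical id scheme
        # The leading option now identifies the family, so drop it from the row.
        rest = {name: value for name, value in values.items() if name != leading}
        families[new_id].append({**variant, "option_values": rest, "variant_of": new_id})
    return dict(families)
```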

**Out of stock.** When `add_to_cart` names a variant that exists but cannot be bought, raise
`Unavailable` with a message of ids only: what is out, and which sibling variants are in
stock. The executor relays it and nothing is written. The retail, travel, and telecom examples
do this. Use `NotOffered` and the `enable_*` switches for things the store does not sell at all.
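
A minimal sketch with the Trail Tee variants. `Unavailable` is redefined locally so the block
runs alone; the `add_variant` helper, the dict cart, and the message wording are
hypothetical.

```python
class Unavailable(Exception):
    """Local stand-in for the repo's exception of the same name."""


VARIANTS = {
    "V-1": {"variant_of": "P-88", "in_stock": True},
    "V-2": {"variant_of": "P-88", "in_stock": False},
    "V-3": {"variant_of": "P-88", "in_stock": True},
}


def add_variant(cart: dict, variant_id: str, quantity: int) -> None:
    """Hypothetical helper: cart maps variant id to quantity."""
    variant = VARIANTS[variant_id]
    if not variant["in_stock"]:
        siblings = sorted(
            vid
            for vid, other in VARIANTS.items()
            if other["variant_of"] == variant["variant_of"] and other["in_stock"]
        )
        # Products appear by id only, and the raise comes before any write.
        raise Unavailable(
            f"{variant_id} is out of stock; in stock: {', '.join(siblings) or 'none'}"
        )
    cart[variant_id] = cart.get(variant_id, 0) + quantity
```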

## Step 5: Apply merchant writes to families

| Write | Id it names (family or variant) | Result when it names the family id |
|---|---|---|
| Price update | A variant | Held by the executor, which points at the variant ids; "all sizes up 5%" is one item per variant |
| Restock | A variant | Held the same way |
| Pause or activate | Either | Takes every variant off sale or back on |
| Promotion | Either | Expands to one line per variant, each with its own before and after price; each line counts toward the items-per-change limit |
| Content edit | Either | Edits shared content; a backend whose variants share the family's content fields refuses those fields on a variant, as the retail example does |
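
The promotion row can be sketched as an expansion followed by the limit check.
`expand_promotion`, `max_items`, the line fields, and rounding half up to the cent are
assumptions.

```python
from decimal import ROUND_HALF_UP, Decimal

FAMILIES = {"P-88": ["V-1", "V-2", "V-3"]}
PRICES = {"V-1": Decimal("24.00"), "V-2": Decimal("24.00"), "V-3": Decimal("26.00")}


def expand_promotion(target_id: str, percent_off: int, max_items: int) -> list:
    """Hypothetical helper: one line per variant, each with its own prices."""
    ids = FAMILIES.get(target_id, [target_id])  # a non-family id stands for itself
    if len(ids) > max_items:  # the limit counts expanded lines, not the family
        raise ValueError(f"{len(ids)} items exceed the limit of {max_items}")
    lines = []
    for item_id in ids:
        before = PRICES[item_id]
        after = (before * (100 - percent_off) / 100).quantize(
            Decimal("0.01"), rounding=ROUND_HALF_UP
        )
        lines.append({"id": item_id, "before": before, "after": after})
    return lines
```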

If your domain's price field has another name (a nightly rate, a fare), add that name to
`price_bearing_fields` on the merchant config; otherwise the price cap is not checked for it.
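
A sketch of why an unlisted name slips through. `breaks_cap` is hypothetical; `nightly_rate`
is the field the travel example adds, and `max_price_delta_pct` is the cap on a permanent move.

```python
def breaks_cap(
    field: str, before: float, after: float, price_bearing_fields: tuple, max_price_delta_pct: float
) -> bool:
    """Hypothetical check: True when a listed field moves by more than the cap."""
    if field not in price_bearing_fields:
        return False  # unlisted fields are never compared with the cap
    # This sketch needs before to be positive.
    return abs(after - before) / before * 100 > max_price_delta_pct
```

Doubling `nightly_rate` passes while only `price` is listed, and is caught once the name is
added.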

A price update below the floor is refused; a promotion that takes an item below its floor is
staged with a note naming the item and the floor, since a clearance below cost is a decision
the operator may make knowingly. Pass each target's `PricingContext` as `pricing=` when
staging so the ledger can write that note. At apply, pass the ledger a `live_value` lookup that
returns an item's current value; a change staged against a value that has since moved is then
refused, with a note to re-stage it from the current value.
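
A sketch of both rules, not the ledger's API. `PriceMove`, `check_floor`, `apply_if_current`, and
`Refused` are hypothetical, and a plain `floor` number stands in for the `PricingContext`.

```python
from dataclasses import dataclass
from typing import Callable, Optional


class Refused(Exception):
    """Hypothetical exception: the change is not staged or not applied."""


@dataclass(frozen=True)
class PriceMove:
    item_id: str
    before: float
    after: float
    note: Optional[str] = None


def check_floor(kind: str, item_id: str, before: float, after: float, floor: float) -> PriceMove:
    if after >= floor:
        return PriceMove(item_id, before, after)
    if kind == "promotion":  # allowed below the floor, but flagged for the operator
        return PriceMove(item_id, before, after, f"{item_id} is below its floor {floor}")
    raise Refused(f"{item_id}: {after} is below the floor {floor}")


def apply_if_current(change: PriceMove, live_value: Callable[[str], float], store: dict) -> None:
    # Compare with the value now, not the one seen at staging time.
    current = live_value(change.item_id)
    if current != change.before:
        raise Refused(f"{change.item_id} is now {current}; re-stage from the current value")
    store[change.item_id] = change.after
```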

## Step 6: Return `None` for figures your platform cannot supply

Never return a stand-in zero. Return `None` and say why in a short note.

| Where | What to return |
|---|---|
| Business snapshot | `None` for traffic, conversion rate, or average order value when the platform lacks it; the note says which |
| Metric series | An empty series with a note saying why |
| Campaign | `None` for spend or revenue the channel does not report |
| Pricing context | `min_price_basis`: whether the floor is the item's cost or a store rule |
| Inventory alerts, order issues | Alerts and issues derived from stock and orders when the platform has no such object; only the kinds you can compute |
| Merchant context | A `limitations` list (source and one clause each) for store-wide gaps, such as a short order history |

The retail merchant example returns two limitations: a 90-day order history and an email
channel that reports no revenue.
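
A minimal sketch of the business snapshot row. The function name, the dict keys, and the note
wording are assumptions; `types.py` defines the real record.

```python
from typing import Optional


def business_snapshot(revenue: float, orders: int, visits: Optional[int]) -> dict:
    """Hypothetical snapshot: missing figures are None, never zero."""
    figures = {
        "traffic": visits,
        # Undefined without visits, whether unreported or zero.
        "conversion_rate": orders / visits if visits else None,
        # Undefined without orders.
        "average_order_value": revenue / orders if orders else None,
    }
    missing = [name for name, value in figures.items() if value is None]
    note = f"Not available: {', '.join(missing)}" if missing else None
    return {**figures, "note": note}
```

A reported zero stays zero: `visits=0` gives a traffic of 0, and only the ratio that depends on
it becomes `None`.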

## Where to see it in the examples

- Retail catalog: a mattress by size (one size out of stock, prices that step), a pillowcase
  set by size and color (one combination out of stock), a tinted moisturizer in six shades
  at one price, and a weighted blanket whose description states the rule for choosing a
  weight.
- Telecom catalog: a phone by storage and color, with an installment per variant.
- The fixtures list each variant compactly under its family; the shared loader fills in the rest
  and derives the options. The wire shape is what the details tool returns.
- Retail and telecom `merchant_inventory.json` hold the matching variant rows; the retail
  merchant context shows `limitations`; the entertainment example shows a fixed-order flow.
