# Deployment platforms

The code calls the Anthropic API by default. Each runtime path has one place where a
deployment points it at GCP Vertex AI, AWS Bedrock, Microsoft Foundry, or an in-house
gateway instead. Everything here applies to both roles, shopping and merchant. The examples
use the shopping names; `MerchantAgent`, `merchant_agent_sdk`, and
`merchant-agent/managed-agents/` substitute one for one.

## Support matrix

| Path | Anthropic API | GCP Vertex AI | AWS Bedrock | Microsoft Foundry | In-house gateway |
|---|---|---|---|---|---|
| Messages API runtimes | Yes | Yes | Yes | Yes | Yes |
| Agent SDK runtimes | Yes | Yes | Yes | Yes | Yes |
| Managed Agents | Yes | No | No¹ | No | Yes² |
| Merchant analysis, hosted code execution | Yes | No | No | Yes³ | No |
| Merchant analysis, `execute_analysis_query` | Yes | Yes | Yes | Yes | Yes |

How each path selects the platform:

| Path | Where set | Anthropic API | GCP Vertex AI | AWS Bedrock | Microsoft Foundry | In-house gateway |
|---|---|---|---|---|---|---|
| Messages API runtimes | `client=` on the agent | default | `AsyncAnthropicVertex` | `AsyncAnthropicBedrockMantle` or `AsyncAnthropicBedrock` | `AsyncAnthropicFoundry` | `AsyncAnthropic(base_url=..., auth_token=...)` |
| Agent SDK runtimes | `options.env` | default | `CLAUDE_CODE_USE_VERTEX=1` | `CLAUDE_CODE_USE_BEDROCK=1` or `CLAUDE_CODE_USE_MANTLE=1` | `CLAUDE_CODE_USE_FOUNDRY=1` | `ANTHROPIC_BASE_URL` |
| Managed Agents | `ANTHROPIC_API_URL` for the deploy script | default | — | — | — | `ANTHROPIC_API_URL` |

¹ See the AWS note below.

² Through a pass-through proxy for the deploy script and session endpoints; see
"Managed Agents: the endpoint".

³ Foundry deployments hosted on Anthropic only.

The two analysis rows apply to merchant deployments with `enable_analysis` on. Hosted code
execution (`analysis_use_code_execution`) mounts the `code_execution_20260120` server tool,
which the Anthropic API serves; a Foundry deployment hosted on Anthropic also serves it.
`MerchantBackend.execute_analysis_query` runs in your infrastructure and returns an
ordinary tool result, so it works everywhere. The retail example uses the query method and
mounts the sandbox only when `MERCHANT_ANALYSIS_CODE_EXECUTION=1` is set.
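
A minimal sketch of how a host might derive `analysis_use_code_execution` from those two
rules. The helper and the platform labels are hypothetical; only the environment variable
and the set of platforms that serve the sandbox come from the text.

```python
from collections.abc import Mapping

# Hypothetical labels for the platforms that serve the hosted sandbox.
HOSTED_EXECUTION_PLATFORMS = {"anthropic", "foundry-on-anthropic"}


def wants_hosted_sandbox(platform: str, env: Mapping[str, str]) -> bool:
    """Hypothetical helper: a value for `analysis_use_code_execution`."""
    if env.get("MERCHANT_ANALYSIS_CODE_EXECUTION") != "1":
        return False  # Not opted in: analysis stays on `execute_analysis_query`.
    if platform not in HOSTED_EXECUTION_PLATFORMS:
        # Opted in where the server tool is not served: fail at startup.
        raise ValueError(f"{platform} does not serve hosted code execution")
    return True
```

Raising at startup surfaces the mismatch before a merchant asks for an analysis.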

AWS note: Managed Agents runs on Anthropic-operated infrastructure, so it has no Vertex,
Bedrock, or Foundry variant. On AWS it is available through
[Claude Platform on AWS](https://platform.claude.com/docs/en/build-with-claude/claude-platform-on-aws),
which serves the same `/v1` endpoints with AWS authentication, an `anthropic-workspace-id`
header, and first-party model ids. The deploy script sends neither AWS authentication nor
that header; follow the platform guide for that route.

## Models

The model is a string in the config. Each role config has `model` and `memory_model`; the
merchant config adds `analysis_model`. The SDK runtimes copy the model into their options,
and the manifests set it as `model.id` in `agent.yaml`. The runtimes read only the Claude
version from the id ("Earlier models", below), so a platform move is a config change. Id
grammar differs by platform; confirm each id against your platform's catalog.

| Field | Repo default | Anthropic API, gateways | GCP Vertex AI | AWS Bedrock (Mantle) | AWS Bedrock (Invoke API) | Microsoft Foundry |
|---|---|---|---|---|---|---|
| Shopping `model` | `claude-sonnet-5-5` | `claude-sonnet-5-5` | `claude-sonnet-5-5` | `anthropic.<SERVED_MODEL>` | `<INFERENCE_PROFILE_ID>` | `claude-sonnet-5-5` |
| Merchant `model` | `claude-opus-5-5` | `claude-opus-5-5` | `claude-opus-5-5` | `anthropic.<SERVED_MODEL>` | `<INFERENCE_PROFILE_ID>` | `claude-opus-5-5` |
| `memory_model` | `claude-haiku-4-5-20251001` | `claude-haiku-4-5-20251001` | `claude-haiku-4-5@20251001` | `anthropic.<SERVED_MODEL>` | `<INFERENCE_PROFILE_ID>` | `claude-haiku-4-5` |

- Vertex writes dated snapshots with `@`.
- Bedrock has two endpoints. Mantle speaks the Messages API and takes dateless
  `anthropic.` ids from its own lineup; the Invoke API takes inference-profile ids from your
  account's catalog (region-prefixed; older ones are dated and end in `-v1:0`).
- Foundry takes the name of a deployment in your resource; the values above are the
  defaults, which match the dateless first-party ids.
- Managed Agents takes first-party ids.
- All three model fields (`model`, `memory_model`, `analysis_model`) go through the same
  client, so all three ids must exist on the platform it targets.
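
The grammar rules can be sketched as a rewrite of a first-party id. The function and the
platform labels are hypothetical, and the sketch assumes a snapshot date is a trailing
eight-digit suffix. It yields a candidate to check against the catalog, not proof that the
platform serves the model.

```python
import re

# Assumption: a snapshot date is a trailing -YYYYMMDD suffix.
DATE_SUFFIX = re.compile(r"-(\d{8})$")


def candidate_id(first_party_id: str, platform: str) -> str:
    """Hypothetical helper: the likely spelling of an id on `platform`."""
    dateless = DATE_SUFFIX.sub("", first_party_id)
    if platform in ("anthropic", "gateway", "managed-agents"):
        return first_party_id
    if platform == "vertex":
        return DATE_SUFFIX.sub(r"@\1", first_party_id)  # Dateless ids pass unchanged.
    if platform == "mantle":
        return f"anthropic.{dateless}"
    if platform == "foundry":
        return dateless  # The default deployment name; yours may differ.
    # Invoke API profile ids come from your account's catalog, so they cannot be derived.
    raise ValueError(f"look up the {platform} id in your catalog")


print(candidate_id("claude-haiku-4-5-20251001", "vertex"))  # claude-haiku-4-5@20251001
```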

Every call on `model`, and every call the merchant's analysis delegate makes on
`analysis_model`, requests thinking in the configured `thinking_mode` at the role config's
`thinking_effort`. Every model from 4.6 on accepts `adaptive`, the default mode; only the
models that document `between_tools` accept it. A `thinking_effort` of `None` turns thinking
off, which a model older than 4.6 needs; the 5.5 models always think, so for them `None`
means `low` instead. The Agent SDK runtimes pass the effort as `options.effort`, and the
manifests carry it as `model.effort`, since a bare id runs at the platform's default effort.
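
A minimal sketch of the effort rule, with the Claude version as a `(major, minor)` pair. The
helper is hypothetical.

```python
from typing import Optional


def effective_effort(
    version: tuple[int, int], thinking_effort: Optional[str]
) -> Optional[str]:
    """Hypothetical helper: the effort a call runs at, or None for no thinking."""
    if thinking_effort is None and version == (5, 5):
        return "low"  # The 5.5 models always think.
    return thinking_effort  # None turns thinking off, which a model older than 4.6 needs.
```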

### Earlier models

Models after Claude 5.0 sign their thinking over the conversation before it, refuse a forced
`tool_choice`, and return text written beside a tool call as a hidden thinking block. The
config's `append_only_history` is true for them, and that flag picks the turn loop:

| | 5.5 models | Earlier models |
|---|---|---|
| Per-request context | A system message kept in the stored conversation | A second system block |
| Grounding gates, the merchant's staging reminder | Off | On |
| The reply's text | After the components, in a round of its own | Ahead of the components; the chips end the turn (`close_on_presentation`) |
| Long sessions | `clear_tool_results_above_tokens` | `compact_history_above_tokens` |

A stored conversation can continue on either kind of model. A `model` that holds no Claude
id (a Bedrock profile ARN, a gateway alias) counts as an earlier model; when the model behind
it is a later one, set `underlying_model` to that model's id, such as `claude-sonnet-5-5`.
The version of an `analysis_model` is read from its own id.
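
One way to read the version and derive the flag, as a sketch rather than the repo's parser.
The function names, the regular expression, and `my-gateway-alias` are hypothetical, and the
sketch reads `underlying_model` when `model` holds no Claude id.

```python
import re
from typing import Optional

# Ids look like claude-<family>-<major>[-<minor>]; the lookahead keeps a
# snapshot date from being read as the minor version.
VERSION = re.compile(r"claude-[a-z]+-(\d+)(?:-(\d{1,2}))?(?!\d)")


def claude_version(model_id: str) -> Optional[tuple[int, int]]:
    """Hypothetical helper: (major, minor), or None when the id holds no Claude id."""
    match = VERSION.search(model_id)  # search, so platform prefixes are skipped
    if match is None:
        return None
    return int(match.group(1)), int(match.group(2) or 0)


def is_append_only(model: str, underlying_model: Optional[str] = None) -> bool:
    """Hypothetical helper: true only for models after Claude 5.0."""
    version = claude_version(model)
    if version is None and underlying_model:
        version = claude_version(underlying_model)
    return version is not None and version > (5, 0)


print(is_append_only("my-gateway-alias"))  # False
print(is_append_only("my-gateway-alias", "claude-sonnet-5-5"))  # True
```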

### Long sessions

On the 5.5 models the Messages API runtimes keep the stored conversation append-only and
never trim it, so the model's context window bounds a session. A turn that reaches the
window ends with a notice to start a new conversation, and the API refuses a longer request.

For sessions that run long, `clear_tool_results_above_tokens` turns on the API's server-side
context editing: once a request passes that many input tokens, the server clears the
oldest tool results from its own copy of the conversation before the model reads it,
keeping the most recent three (the API's default). The stored history, its signed thinking
blocks, and the gates' session state are untouched, and a call on which the server cleared
something logs one more line with the counts.

The field defaults to 0 (off) because the feature is in beta on every platform. Use the
API's own default trigger, 100,000: every clearing re-reads the messages after the cleared
results instead of taking them from cache, so a lower trigger pays that cost more often.

On requests that carry the field, the runtimes pass the beta name
`context-management-2025-06-27` through the SDK's `betas` parameter, which becomes the
`anthropic-beta` header (and, on the Bedrock Invoke API, the body's `anthropic_beta` list
as well); a gateway in front of the API has to let that header through. The Agent SDK and
Managed Agents compact long sessions themselves and need nothing here.
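
A minimal sketch of the extra arguments such a request might carry. The helper is
hypothetical. The `context_management` shape and the `clear_tool_uses_20250919` edit type
are assumptions taken from the public context-editing documentation, not from this repo;
confirm them there.

```python
from typing import Any


def context_editing_kwargs(clear_tool_results_above_tokens: int) -> dict[str, Any]:
    """Hypothetical helper: extra keyword arguments for `beta.messages.stream`."""
    if clear_tool_results_above_tokens <= 0:
        return {}  # Off: no beta name and no edits, so the plain call is enough.
    return {
        "betas": ["context-management-2025-06-27"],
        # Assumption: this shape and edit type follow the public API documentation.
        "context_management": {
            "edits": [
                {
                    "type": "clear_tool_uses_20250919",
                    "trigger": {
                        "type": "input_tokens",
                        "value": clear_tool_results_above_tokens,
                    },
                    # No "keep" entry, so the API's default of three applies.
                }
            ]
        },
    }
```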

The signed thinking also covers the system prompt and the tool list. When a release changes
either, or when a conversation that an earlier model compacted returns to a 5.5 model, start
a new session or drop the stored `thinking` blocks; otherwise the API can refuse them.
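
A minimal sketch of the second option, assuming the conversation is stored as Messages API
dicts whose `content` is a string or a list of typed blocks. The helper is hypothetical.

```python
from typing import Any

THINKING_TYPES = {"thinking"}


def drop_thinking(messages: list[dict[str, Any]]) -> list[dict[str, Any]]:
    """Hypothetical helper: a copy of the conversation without thinking blocks."""
    cleaned = []
    for message in messages:
        content = message["content"]
        if isinstance(content, list):
            content = [b for b in content if b.get("type") not in THINKING_TYPES]
            if not content:
                continue  # Skip a message with no blocks left.
        cleaned.append({**message, "content": content})
    return cleaned
```

The function returns a new list, so the stored original survives until you choose to
overwrite it.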

## Messages API runtimes: the `client` argument

`ShoppingAgent` and `MerchantAgent` take an optional `client`. Without one they construct
`AsyncAnthropic`, which reads `ANTHROPIC_API_KEY`, `ANTHROPIC_AUTH_TOKEN`, and
`ANTHROPIC_BASE_URL` from the environment; exporting the last two points the example APIs
at a gateway. When a `client` is passed, every call uses it: the turn loop
(`messages.stream`, or `beta.messages.stream` when server-side clearing is on), memory
extraction, and the analysis delegate (`messages.create`). Any async client in the
`anthropic` package fits. The parameter is annotated `AsyncAnthropic`, so a type checker
needs a `cast` for the platform classes.

```python
from pathlib import Path

from anthropic import (
    AsyncAnthropic,
    AsyncAnthropicBedrockMantle,
    AsyncAnthropicFoundry,
    AsyncAnthropicVertex,
)
from shopping_agent import ShoppingAgentConfig
from shopping_agent_runtime import ShoppingAgent

your_backend = ...  # Placeholder: replace with your backend instance.
common = dict(backend=your_backend, skills_dir=Path("shopping-agent/skills"))

# GCP Vertex AI: pip install "anthropic[vertex]"; Application Default Credentials.
agent = ShoppingAgent(
    **common,
    config=ShoppingAgentConfig(memory_model="claude-haiku-4-5@20251001"),
    client=AsyncAnthropicVertex(project_id="your-project", region="global"),
)

# AWS Bedrock, Mantle endpoint: the standard AWS credential chain.
agent = ShoppingAgent(
    **common,
    config=ShoppingAgentConfig(
        model="anthropic.your-served-model", memory_model="anthropic.claude-haiku-4-5"
    ),
    client=AsyncAnthropicBedrockMantle(aws_region="us-east-1"),
)

# Microsoft Foundry: an Azure API key, or azure_ad_token_provider= for Entra ID.
agent = ShoppingAgent(
    **common,
    config=ShoppingAgentConfig(memory_model="claude-haiku-4-5"),
    client=AsyncAnthropicFoundry(resource="your-resource", api_key="your-azure-key"),
)

# In-house gateway: it must serve /v1/messages with SSE streaming.
agent = ShoppingAgent(
    **common,
    client=AsyncAnthropic(base_url="https://llm-gateway.internal.example", auth_token="your-token"),
)
```

The packages declare `anthropic>=0.91`, the release that adds `AsyncAnthropicBedrockMantle`,
the newest of the client classes above.
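
To satisfy a type checker, the `cast` can live in one place. A minimal sketch; the helper
name is hypothetical.

```python
from typing import TYPE_CHECKING, cast

if TYPE_CHECKING:
    from anthropic import AsyncAnthropic  # Imported for the type checker only.


def as_agent_client(client: object) -> "AsyncAnthropic":
    """Hypothetical helper: retype a platform client for the `client` parameter."""
    # cast() does nothing at run time; it returns the same object.
    return cast("AsyncAnthropic", client)
```

Pass it as `client=as_agent_client(AsyncAnthropicVertex(project_id="your-project", region="global"))`.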

## Agent SDK runtimes: the CLI environment

The SDK runtimes construct no HTTP client. `claude-agent-sdk` starts the Claude Code CLI,
and the CLI selects the platform from its environment. `make_options()` returns
`(options, toolset)`; add the platform variables to `options.env` before opening the client.
The SDK overlays `env` on the inherited environment, so only the platform variables need
listing.

```python
import asyncio

from claude_agent_sdk import ClaudeSDKClient
from shopping_agent_sdk import make_options


async def main() -> None:
    options, toolset = make_options()
    # Select Bedrock's Invoke API and its model id before the CLI starts.
    options.env.update({"CLAUDE_CODE_USE_BEDROCK": "1", "AWS_REGION": "us-east-1"})
    options.model = "us.anthropic.claude-sonnet-5-5"
    async with ClaudeSDKClient(options=options) as client:
        ...


asyncio.run(main())
```

| Target | Required | Credentials | Model ids | Optional |
|---|---|---|---|---|
| AWS Bedrock, Invoke API | `CLAUDE_CODE_USE_BEDROCK=1` | AWS standard chain | inference-profile ids | `ANTHROPIC_BEDROCK_BASE_URL` |
| AWS Bedrock, Mantle | `CLAUDE_CODE_USE_MANTLE=1` | AWS standard chain | `anthropic.` ids | `ANTHROPIC_BEDROCK_MANTLE_BASE_URL`, `CLAUDE_CODE_SKIP_MANTLE_AUTH`⁴ |
| GCP Vertex AI | `CLAUDE_CODE_USE_VERTEX=1`, `ANTHROPIC_VERTEX_PROJECT_ID`, `CLOUD_ML_REGION` | Application Default Credentials | first-party ids, with `@` before a date | `ANTHROPIC_VERTEX_BASE_URL` |
| Microsoft Foundry | `CLAUDE_CODE_USE_FOUNDRY=1`, `ANTHROPIC_FOUNDRY_RESOURCE` or `ANTHROPIC_FOUNDRY_BASE_URL` | `ANTHROPIC_FOUNDRY_API_KEY`, or Entra ID via the Azure default chain | deployment names | `ANTHROPIC_DEFAULT_SONNET_MODEL`, `ANTHROPIC_DEFAULT_OPUS_MODEL`⁵ |
| In-house gateway | `ANTHROPIC_BASE_URL` | `ANTHROPIC_AUTH_TOKEN` or `ANTHROPIC_API_KEY` | first-party ids | `ANTHROPIC_CUSTOM_HEADERS` |

⁴ Set to `1` when a gateway signs the requests.

⁵ Pin the deployment names the CLI uses for its Sonnet and Opus calls.

Set `ANTHROPIC_DEFAULT_HAIKU_MODEL` when the platform needs its own id for the CLI's
small-model calls. These variables belong to Claude Code; its documentation is the
reference.
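
The table's "Required" column can be checked before the CLI starts. A minimal sketch; the
helper and the target labels are hypothetical, while the variable names come from the
table. It checks the overlaid result, since a required variable may already be inherited.

```python
from collections.abc import Mapping

# Hypothetical target labels mapped to the variable that selects the platform.
SELECTOR = {
    "bedrock": "CLAUDE_CODE_USE_BEDROCK",
    "mantle": "CLAUDE_CODE_USE_MANTLE",
    "vertex": "CLAUDE_CODE_USE_VERTEX",
    "foundry": "CLAUDE_CODE_USE_FOUNDRY",
    "gateway": None,  # Selected by the base URL alone.
}
# Each tuple is satisfied when any one of its variables is set.
REQUIRED = {
    "vertex": [("ANTHROPIC_VERTEX_PROJECT_ID",), ("CLOUD_ML_REGION",)],
    "foundry": [("ANTHROPIC_FOUNDRY_RESOURCE", "ANTHROPIC_FOUNDRY_BASE_URL")],
    "gateway": [("ANTHROPIC_BASE_URL",)],
}


def platform_env(
    target: str, settings: Mapping[str, str], inherited: Mapping[str, str]
) -> dict[str, str]:
    """Hypothetical helper: the variables to add to `options.env`."""
    env = dict(settings)
    selector = SELECTOR[target]
    if selector:
        env[selector] = "1"
    effective = {**inherited, **env}  # What the CLI sees after the overlay.
    for group in REQUIRED.get(target, []):
        if not any(effective.get(name) for name in group):
            raise ValueError(f"{target} needs {' or '.join(group)}")
    return env
```

Apply it with `options.env.update(platform_env("vertex", settings, os.environ))`, where
`settings` is your own dict of platform variables.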

## Managed Agents: the endpoint

`scripts/deploy_managed_agent.sh` reads `ANTHROPIC_API_KEY` and posts to `ANTHROPIC_API_URL`
(default `https://api.anthropic.com`; the other two paths read `ANTHROPIC_BASE_URL`). A
gateway at that address must proxy `/v1/skills` (multipart), `/v1/agents`, and, for your
host application, `/v1/environments`, `/v1/sessions`, and the session event stream, with
the `anthropic-beta` headers intact. A gateway that fronts only `/v1/messages` does not
serve this path.

```bash
# Dry run (the default) against a gateway; add --live to deploy.
ANTHROPIC_API_URL=https://llm-gateway.internal.example \
  scripts/deploy_managed_agent.sh shopping-agent/managed-agents/shopping-agent
```
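
A minimal sketch for comparing a gateway's routes with that list, assuming the gateway
matches on path prefixes and the event stream sits under `/v1/sessions`. The helper is
hypothetical and checks paths only, not multipart uploads, streaming, or headers.

```python
from collections.abc import Iterable

DEPLOY_PATHS = ("/v1/skills", "/v1/agents")
# Assumption: the session event stream is served under /v1/sessions.
HOST_PATHS = ("/v1/environments", "/v1/sessions")


def missing_paths(prefixes: Iterable[str], host_app: bool = True) -> list[str]:
    """Hypothetical helper: required paths that no proxied prefix covers."""
    roots = [prefix.rstrip("/") for prefix in prefixes]
    needed = DEPLOY_PATHS + (HOST_PATHS if host_app else ())
    # Compare on segment boundaries so /v1/agent does not cover /v1/agents.
    return [
        path
        for path in needed
        if not any(path == root or path.startswith(root + "/") for root in roots)
    ]


print(missing_paths(["/v1/messages"], host_app=False))  # ['/v1/skills', '/v1/agents']
```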

## What the tests cover

`tests/test_platform_seams.py` constructs each platform client with placeholder credentials
and checks that both Messages API runtimes bind it, and that each environment above reaches
`ClaudeAgentOptions` in both SDK runtimes. `scripts/verify_all.py` performs both deploy dry
runs. No test holds cloud credentials, so none talks to a live platform; run a conversation
on your platform before relying on it. To drive either agent with no credentials at all,
script the model with `commerce_common.testing.FakeClient`.
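
A first live check might send one short request per configured model id through the client
you plan to pass. A minimal sketch; the helper, the prompt, and the token limit are
hypothetical. It shows that the ids resolve, not that a full agent turn works.

```python
import asyncio
from collections.abc import Iterable
from typing import Any, Optional


async def check_models(client: Any, model_ids: Iterable[str]) -> dict[str, Optional[str]]:
    """Hypothetical helper: map each id to None on success, or to the error text."""

    async def probe(model_id: str) -> Optional[str]:
        try:
            await client.messages.create(
                model=model_id,
                max_tokens=64,  # Assumption: enough for the request to be accepted.
                messages=[{"role": "user", "content": "Reply with OK."}],
            )
        except Exception as error:  # Report every failure instead of stopping at one.
            return f"{type(error).__name__}: {error}"
        return None

    ids = list(dict.fromkeys(model_ids))  # De-duplicate and keep the order.
    results = await asyncio.gather(*(probe(model_id) for model_id in ids))
    return dict(zip(ids, results))
```

Call it with the config's `model` and `memory_model`, plus `analysis_model` for a merchant
deployment.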
